# handoffs/: end-of-semester case handoff memos

One folder per semester, each holding one handoff memo per active case. `/legal-clinic:semester-handoff` produces the memos at the end of the semester; incoming students read the memos for the cases they inherit during `/legal-clinic:ramp`.

## Layout

```
handoffs/
├── _README.md                             # this file
└── [YYYY-semester]/                       # e.g., 2026-spring, 2026-fall
    ├── _summary.md                        # cross-case rollup: which cases transition, from whom to whom
    ├── [case-id].md                       # one per active case
    └── ...
```

## Slug / folder conventions

Semester folder: `[year]-[spring|summer|fall]`. Examples:
- `2026-spring`
- `2026-summer`
- `2026-fall`

Case memo: name the file `[case-id].md`, using the `case_id` from `deadlines.yaml` or the intake record, so the name matches the case's other files.
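
A minimal sketch of these naming rules as a path builder. The helper `memo_path`, the sample ID `case-001`, and the extra checks on the case ID are assumptions for illustration; the clinic's commands may validate names differently.

```python
import re
from pathlib import PurePosixPath

# Folder convention: four-digit year, then spring, summer, or fall.
SEMESTER_RE = re.compile(r"[0-9]{4}-(spring|summer|fall)")


def memo_path(semester: str, case_id: str) -> PurePosixPath:
    """Hypothetical helper: return the handoff memo path for one case."""
    if not SEMESTER_RE.fullmatch(semester):
        raise ValueError(f"bad semester folder name: {semester!r}")
    # Assumption: a case ID is non-empty, contains no "/", and has no leading
    # underscore, so it cannot collide with _summary.md.
    if not case_id or "/" in case_id or case_id.startswith("_"):
        raise ValueError(f"bad case id: {case_id!r}")
    return PurePosixPath("handoffs") / semester / f"{case_id}.md"


# "case-001" is a hypothetical case ID.
print(memo_path("2026-spring", "case-001"))  # handoffs/2026-spring/case-001.md
```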

## What a handoff memo contains

- Case summary (facts, practice area, current posture)
- Outgoing student's name and the relationship built with the client (if relevant)
- Pending deadlines (pulled from `deadlines.yaml`)
- Open issues and pending decisions
- Communications history (pulled from `client-comms/[case-id]/log.md`)
- Documents drafted or filed to date (pointers to case files)
- What the incoming student needs to know or do first
- Professor's flags for the incoming student (if any)
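
One way to picture a handoff memo is a fixed list of sections, sketched here as a small renderer. The title line and the five headings come from the memo template in the semester-handoff skill; the placeholder text, `render_memo`, and the sample data are this sketch's own.

```python
# Headings from the semester-handoff skill's memo template.
SECTIONS = [
    "Where we are",
    "Pending deadlines",
    "What's been done",
    "What's open",
    "Documents drafted / filed",
]
PLACEHOLDER = "_Not filled in._"  # this sketch's wording for an empty section


def render_memo(case_name: str, semester: str, content: dict) -> str:
    """Hypothetical helper: build markdown with every section present."""
    lines = [f"# Case Handoff — {case_name} — {semester}"]
    for title in SECTIONS:
        # Sections missing from `content` get the placeholder instead of being dropped.
        lines += ["", f"## {title}", "", content.get(title, PLACEHOLDER)]
    return "\n".join(lines) + "\n"


# Hypothetical case name and content.
memo = render_memo("Sample case", "2026-spring", {"What's open": "Call the client."})
print(memo)
```

Keeping empty sections visible lets the incoming student spot a gap and ask about it, rather than assume the memo is complete.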

## Workflow

1. The professor (or each departing student, for their own cases) runs `/legal-clinic:semester-handoff` about 1-2 weeks before the semester ends.
2. The command writes one memo per case plus `_summary.md`.
3. The incoming cohort runs `/legal-clinic:ramp` at the start of the next semester; it surfaces the handoff memos for the cases assigned to each new student.
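
The file-level effect of steps 2 and 3 can be sketched as follows. This is not the implementation of either command: `write_handoffs`, `memos_for`, and the sample case IDs and names are hypothetical. The summary here holds only the title and the Transitions table from the semester-handoff skill's summary template.

```python
import tempfile
from pathlib import Path


def write_handoffs(root: Path, semester: str, memos: dict, transitions: dict) -> None:
    """Step 2 (hypothetical): write one memo per case plus _summary.md."""
    folder = root / semester
    folder.mkdir(parents=True, exist_ok=True)
    for case_id, text in memos.items():
        (folder / f"{case_id}.md").write_text(text, encoding="utf-8")
    # Transitions table: one row per case.
    rows = [
        f"# Cohort Handoff Summary — {semester}",
        "",
        "## Transitions",
        "",
        "| Case | Outgoing | Incoming | Practice area | Urgency |",
        "|---|---|---|---|---|",
    ]
    rows += [f"| {cid} | {old} | {new} | {area} | {urgency} |"
             for cid, (old, new, area, urgency) in sorted(transitions.items())]
    (folder / "_summary.md").write_text("\n".join(rows) + "\n", encoding="utf-8")


def memos_for(root: Path, semester: str, assigned: list) -> dict:
    """Step 3 (hypothetical): map each assigned case to its memo text, or None."""
    result = {}
    for case_id in assigned:
        memo = root / semester / f"{case_id}.md"
        result[case_id] = memo.read_text(encoding="utf-8") if memo.is_file() else None
    return result


# Demo with hypothetical data in a throwaway directory.
with tempfile.TemporaryDirectory() as tmp:
    root = Path(tmp) / "handoffs"
    write_handoffs(root, "2026-spring", {"case-001": "memo text"},
                   {"case-001": ("student-a", "student-b", "housing", "standard")})
    summary = (root / "2026-spring" / "_summary.md").read_text(encoding="utf-8")
    surfaced = memos_for(root, "2026-spring", ["case-001", "case-002"])

print(surfaced)  # {'case-001': 'memo text', 'case-002': None}
```

Returning `None` for a case with no memo makes a missed handoff show up instead of passing silently.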

## Retention

Handoff memos stay on disk. Past memos serve as the clinic's own record of case transitions and let students trace how a case evolved across semesters.
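
A minimal sketch of collecting one case's retained memos in chronological order, assuming the folder convention in this README and a spring, summer, fall sequence within each calendar year. The helper `case_history` and the sample case ID are hypothetical.

```python
import re
import tempfile
from pathlib import Path

# Assumed order of terms within a calendar year.
TERM_ORDER = {"spring": 0, "summer": 1, "fall": 2}


def case_history(root: Path, case_id: str) -> list:
    """Hypothetical helper: return a case's memo paths, oldest semester first."""
    found = []
    for folder in root.iterdir():
        match = re.fullmatch(r"([0-9]{4})-(spring|summer|fall)", folder.name)
        memo = folder / f"{case_id}.md"
        # Skip non-semester entries and semesters with no memo for this case.
        if match and memo.is_file():
            found.append(((int(match[1]), TERM_ORDER[match[2]]), memo))
    return [memo for _, memo in sorted(found)]


# Demo with a hypothetical case in a throwaway directory.
with tempfile.TemporaryDirectory() as tmp:
    root = Path(tmp)
    for semester in ("2026-fall", "2025-fall", "2026-spring"):
        (root / semester).mkdir()
        (root / semester / "case-001.md").write_text("memo", encoding="utf-8")
    order = [memo.parent.name for memo in case_history(root, "case-001")]

print(order)  # ['2025-fall', '2026-spring', '2026-fall']
```

The explicit term order matters because a plain alphabetical sort would place `2026-fall` before `2026-spring`.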
